Connecting your tools

Lesson 8 · 15 min

In this lesson

By the end, you’ll be able to:
  • Explain what connectors are and why they matter for your work with Claude
  • Navigate the connector directory and set up your first connection
  • Use connected tools effectively in your conversations with Claude

What are connectors?

Most of what you work on lives outside the conversation: the spreadsheet with this quarter's numbers, the email thread where a decision was made, the project tracker with your team's deadlines. Connectors let Claude reach the tools that hold that work, so you can ask about the real file or thread instead of pasting in a copy. Once a tool is connected, Claude can search it, read from it, and, where the connector allows, take actions in it on your behalf. Connecting a tool usually takes a sign-in and a permissions check. You can disconnect a tool at any time.

Key takeaways

  • Connectors turn Claude from an assistant into an informed collaborator by giving it access to the tools, data, and context you use every day. Instead of starting every conversation from scratch, Claude can work directly with your actual information.
  • Connectors let Claude read information and perform actions on your behalf. Depending on the connector and the permissions you grant, Claude can search your files, retrieve documents, analyze data, create new content, update records, and execute tasks across your connected applications, all from within your conversation.
  • The Model Context Protocol (MCP) powers connectors. Think of MCP as USB-C for AI: a universal standard that lets Claude connect to many different applications through a single, consistent interface. Because the standard is open, developers can build a connector for any tool, and Claude can use it through that same interface.
  • There are two types of connectors: web connectors and desktop extensions. Web connectors link Claude to cloud services like Google Drive, Notion, Slack, and Asana. Desktop extensions run locally on your computer through the Claude Desktop app, giving Claude access to local files and native applications.
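
To see what a "single, consistent interface" means in practice, here is a minimal sketch of a toy connector. MCP messages use JSON-RPC 2.0, and the sketch handles two MCP methods: tools/list (what can this connector do?) and tools/call (run one of those tools). The search_notes tool, the handle function, and the sample notes are hypothetical, and a real server would also handle initialization, transport, and authentication, which are left out here.

```python
import json

# Hypothetical sample data and tool definition, for illustration only.
NOTES = {"Brand voice": "Friendly and direct.", "Q4 budget": "Review due Friday."}

TOOLS = [{
    "name": "search_notes",
    "description": "Find notes whose title contains a keyword",
    "inputSchema": {
        "type": "object",
        "properties": {"query": {"type": "string"}},
        "required": ["query"],
    },
}]


def handle(message: str) -> str:
    """Answer one JSON-RPC request (hypothetical toy server)."""
    request = json.loads(message)
    reply = {"jsonrpc": "2.0", "id": request["id"]}
    method = request["method"]
    if method == "tools/list":
        # Describe the available tools so the client knows what it can call.
        reply["result"] = {"tools": TOOLS}
    elif method == "tools/call":
        params = request["params"]
        if params["name"] == "search_notes":
            # Case-insensitive match against note titles.
            query = params["arguments"]["query"].lower()
            hits = [f"{title}: {body}" for title, body in NOTES.items()
                    if query in title.lower()]
            reply["result"] = {"content": [{"type": "text", "text": "\n".join(hits)}]}
        else:
            # -32602 is the JSON-RPC code for invalid parameters.
            reply["error"] = {"code": -32602, "message": "Unknown tool"}
    else:
        # -32601 is the JSON-RPC code for an unknown method.
        reply["error"] = {"code": -32601, "message": "Method not found"}
    return json.dumps(reply)


call = {
    "jsonrpc": "2.0",
    "id": 1,
    "method": "tools/call",
    "params": {"name": "search_notes", "arguments": {"query": "brand"}},
}
answer = json.loads(handle(json.dumps(call)))
print(answer["result"]["content"][0]["text"])  # Brand voice: Friendly and direct.
```

A notes app, a project tracker, and a payments service would each advertise different tools, but the request and reply shapes stay the same. That shared shape is what lets one client talk to all of them.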

Finding and connecting tools

Anthropic maintains a directory of connectors that you can search and filter by category or type. It includes both kinds of connectors:

  • Web connectors: Cloud services and applications (Gmail, Notion, Slack, Asana, Linear, Stripe, and many more)
  • Desktop extensions: Local tools that run on your computer through the Claude Desktop app

Not sure which kind you need? It depends on where your work lives. In most cases, use a desktop extension for local files and tools on your computer, and a web connector for a service hosted on the internet, like Notion or Slack.

The directory lists connectors rather than individual applications, so one entry can cover several related tools. The Atlassian connector, for example, reaches both Jira and Confluence, so look for Atlassian rather than either app by name. If a tool you need doesn't have its own entry, you may be able to add it as a custom connector instead.
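
The relationship between applications and directory entries can be sketched as a simple lookup. This is a rough model, not the directory's actual data format: the field names and the find_connector function are the example's own.

```python
from typing import Optional

# Hypothetical model of the directory: one entry can cover several apps.
DIRECTORY = {
    "Atlassian": {"type": "web", "apps": {"jira", "confluence"}},
    "Notion": {"type": "web", "apps": {"notion"}},
}


def find_connector(app: str) -> Optional[str]:
    """Return the entry that covers the app, or None if no entry does."""
    wanted = app.lower()
    for name, entry in DIRECTORY.items():
        if wanted in entry["apps"]:
            return name
    return None  # No entry: a custom connector may be an option.


print(find_connector("Jira"))        # Atlassian
print(find_connector("Confluence"))  # Atlassian
print(find_connector("Internal CRM"))  # None
```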

You can also browse connectors from inside Claude: open Customize > Connectors from the left sidebar, or click the + button in the lower left of the chat window, then select Connectors.

Setting up a web connector

Here's how to connect a cloud service:

  1. Find the connector: Open the connector directory, or click + > Connectors in any chat
  2. Click Connect: Select the connector you want to add. On Team and Enterprise plans, an organization Owner needs to add that connector for your organization first
  3. Authenticate: You'll be redirected to the service's login page. Sign in with your existing credentials
  4. Grant permissions: Review the specific permissions Claude is requesting, then authorize access
  5. Test the connection: Return to Claude and try a simple request, like "Can you access my [tool name]?"

Once connected, Claude can search and read within that service and, in some cases, take actions there, depending on the permissions you've granted.
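
If you're curious what happens during the authenticate and grant-permissions steps, here is a minimal sketch, assuming the service uses the OAuth authorization code flow with PKCE, a common pattern for this kind of sign-in. The URLs, client ID, scope names, and function names are all hypothetical, and the final exchange of the code for an access token is left out.

```python
import base64
import hashlib
import secrets
from urllib.parse import parse_qs, urlencode, urlparse

# Hypothetical endpoints and client ID, for illustration only.
AUTHORIZE_URL = "https://auth.example.com/authorize"
REDIRECT_URI = "https://client.example.com/callback"
CLIENT_ID = "example-client"


def pkce_challenge(verifier: str) -> str:
    """SHA-256 hash of the verifier, base64url-encoded without padding."""
    digest = hashlib.sha256(verifier.encode("ascii")).digest()
    return base64.urlsafe_b64encode(digest).rstrip(b"=").decode("ascii")


def build_login_url(scopes: list, verifier: str, state: str) -> str:
    """Build the URL that sends you to the service's own login page."""
    query = urlencode({
        "response_type": "code",
        "client_id": CLIENT_ID,
        "redirect_uri": REDIRECT_URI,
        "scope": " ".join(scopes),  # the permissions you are asked to review
        "state": state,
        "code_challenge": pkce_challenge(verifier),
        "code_challenge_method": "S256",
    })
    return f"{AUTHORIZE_URL}?{query}"


def read_callback(url: str, expected_state: str) -> str:
    """Check the state value, then return the one-time authorization code."""
    params = parse_qs(urlparse(url).query)
    if params.get("state") != [expected_state]:
        raise ValueError("State mismatch: ignoring this response")
    return params["code"][0]


verifier = secrets.token_urlsafe(32)  # kept secret until the token exchange
state = secrets.token_urlsafe(16)     # ties the response to this request
login_url = build_login_url(["tasks.read", "tasks.write"], verifier, state)

# Simulate the service redirecting back after you approve access.
code = read_callback(f"{REDIRECT_URI}?code=abc123&state={state}", state)
print(code)  # abc123
```

In this pattern you type your password only on the service's own login page. The client ends up with a token limited to the scopes you approved, not your credentials.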

Desktop extensions

Desktop extensions run in the Claude Desktop app rather than the web interface. They let Claude interact with local applications, your file system, and native features on macOS or Windows.

Desktop extensions can provide capabilities such as:

  • Local file access for reading and organizing documents
  • Browser control for automated web tasks
  • Native application integration for working with desktop apps on your computer

To install a desktop extension:

  1. Download and install the Claude Desktop app
  2. Open the app and navigate to Settings > Extensions
  3. Browse available extensions and click Install
  4. Follow any additional setup steps specific to that extension
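
For a local file extension, that extra setup might include choosing which folder Claude may use. As a minimal sketch under that assumption, the code below shows one way such an extension could keep reads inside the chosen folder. The is_allowed and read_file functions and the file names are hypothetical and don't describe any particular extension.

```python
import tempfile
from pathlib import Path


def is_allowed(allowed_dir: Path, name: str) -> bool:
    """True if the resolved path sits inside the allowed folder (hypothetical check)."""
    root = allowed_dir.resolve()
    # resolve() collapses ".." segments and follows symlinks before the check.
    target = (root / name).resolve()
    return root in target.parents


def read_file(allowed_dir: Path, name: str) -> str:
    """Read a text file, refusing anything outside the allowed folder."""
    if not is_allowed(allowed_dir, name):
        raise PermissionError(f"{name} is outside the allowed folder")
    return (allowed_dir / name).read_text(encoding="utf-8")


# A temporary folder stands in for the folder you would pick during setup.
with tempfile.TemporaryDirectory() as tmp:
    folder = Path(tmp)
    (folder / "notes.txt").write_text("Agenda for Monday", encoding="utf-8")
    content = read_file(folder, "notes.txt")
    escape_allowed = is_allowed(folder, "../secrets.txt")

print(content)         # Agenda for Monday
print(escape_allowed)  # False
```

Resolving the path before checking it matters: a name like ../secrets.txt looks relative but points outside the folder.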

Using connectors in your work

Once you've connected your tools, Claude can draw on them whenever they're relevant to your request. Here are some practical ways to use connected tools:

Project management (Asana, Linear, Jira)

  • “What are my highest priority tasks due this week?”
  • “Create a new task for reviewing the Q4 budget proposal”
  • “Summarize the status of our product launch project”

Communication (Slack, Gmail)

  • “Find the email thread where we discussed the vendor contract”
  • “Draft a reply to the latest message in the #marketing channel”
  • “What did the team decide about the timeline in yesterday's discussion?”

Documentation (Notion, Google Drive, Confluence)

  • “Search our documentation for our brand voice guidelines”
  • “Summarize the meeting notes from last week's product review”
  • “What does our style guide say about using contractions?”

Business tools (Stripe, PayPal, HubSpot)

  • “Show me revenue trends for the past quarter”
  • “What's the status of the Acme Corp opportunity?”
  • “List recent transactions over $1,000”
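
Requests like these generally become structured tool calls with specific arguments. Here is a rough sketch for the transactions example. The list_transactions tool, its parameters, the sample records, and the reading of “recent” as the last 30 days are all assumptions, not any provider's real API.

```python
from datetime import date, timedelta

# Hypothetical sample records; amounts are in cents to avoid rounding issues.
TODAY = date(2025, 3, 31)
TRANSACTIONS = [
    {"id": "t1", "amount_cents": 250_000, "date": date(2025, 3, 28)},
    {"id": "t2", "amount_cents": 45_000, "date": date(2025, 3, 27)},
    {"id": "t3", "amount_cents": 180_000, "date": date(2025, 1, 5)},
    {"id": "t4", "amount_cents": 100_000, "date": date(2025, 3, 30)},
]


def list_transactions(over_cents: int, days: int) -> list:
    """Hypothetical tool: IDs of transactions above an amount within a date window."""
    cutoff = TODAY - timedelta(days=days)
    return [t["id"] for t in TRANSACTIONS
            if t["amount_cents"] > over_cents and t["date"] >= cutoff]


TOOLS = {"list_transactions": list_transactions}

# One plausible reading of "List recent transactions over $1,000".
# Treating "recent" as 30 days is an assumption.
tool_call = {
    "name": "list_transactions",
    "arguments": {"over_cents": 100_000, "days": 30},
}
result = TOOLS[tool_call["name"]](**tool_call["arguments"])
print(result)  # ['t1']
```

A vague word like “recent” has to become a concrete value somewhere, so if the time range or threshold matters, state it in your request.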

Security and permissions

When you connect Claude to an external service, you grant it access to read, and sometimes modify, data within that service. Keep these points in mind:

  • Scoped access: Permissions are limited to what the connector needs, and you can toggle individual permissions on and off within each application's menu.
  • Claude sees what you see: Claude can only access data you have access to. Connecting your work email gives Claude access to your own inbox, not your CEO's.
  • Revocable at any time: You can disconnect a service in Customize > Connectors or through the third-party service's security settings.
  • Trusted sources only: As with Skills, you can also find or build custom connectors. Exercise the same caution and install connectors only from sources you trust.
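
Scoped access, your own access rights, and revocation combine into one rule: an action goes through only if the service is still connected, the permission is switched on, and you could do the same thing yourself. Here is a minimal sketch of that rule as a mental model. The Connection class, its fields, and the mailbox names are hypothetical and don't reflect how the checks are actually implemented.

```python
from dataclasses import dataclass
from typing import Dict, Set


@dataclass
class Connection:
    """Hypothetical model of one connected service."""
    user_can: Dict[str, Set[str]]  # resource -> actions your own account allows
    enabled: Set[str]              # permissions currently toggled on
    connected: bool = True         # False once you disconnect the service

    def allows(self, action: str, resource: str) -> bool:
        """All three conditions must hold for the action to proceed."""
        return (self.connected
                and action in self.enabled
                and action in self.user_can.get(resource, set()))


email = Connection(user_can={"my_inbox": {"read", "send"}}, enabled={"read"})

print(email.allows("read", "my_inbox"))   # True
print(email.allows("send", "my_inbox"))   # False (permission toggled off)
print(email.allows("read", "ceo_inbox"))  # False (you have no access)

email.connected = False
print(email.allows("read", "my_inbox"))   # False (disconnected)
```

Turning a permission on never widens access beyond what your own account can reach.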

Lesson reflection

Before moving on, consider:

  • Which of your daily work tools would be most valuable to connect to Claude?
  • What tasks currently require you to copy and paste information that connectors could handle automatically?
  • Are there workflows where combining data from multiple connected sources would save you significant time?

What's next

In the next lesson, you'll learn about Enterprise Search, a specialized feature for Claude for Work users. It connects Claude to your organization's knowledge sources, using custom prompts optimized for your company's context.

For more information on connectors and the Model Context Protocol, visit the Anthropic Help Center or explore the connector directory.