Creating with artifacts

Lesson 6 · 10 min

In this lesson

By the end, you’ll be able to:

  • Explain what artifacts are and where your outputs live
  • Create designs, decks, and living documents as artifacts (on paid plans)
  • Edit an artifact directly, with a comment, or by asking in the conversation
  • Share an artifact and control who can see and edit it

What are artifacts?

Artifacts are the outputs you create with Claude: a document, a deck, a design, a dashboard, a prototype. Instead of getting a long block of code or text buried in the chat, you see the real thing take shape in a dedicated window alongside your conversation, ready to use and refine.

Claude creates an artifact when you ask for something that stands on its own — something you'll want to edit, reuse, or share rather than just read once. If you want to ensure Claude creates an artifact, just say so: "Create this as an artifact."

On paid plans, an artifact isn't tied to the conversation that created it: everything you make is saved in the Artifacts tab, so you can come back to it later, keep editing it, and share it with others. Think of the conversation as where you create, and the Artifacts tab as where your outputs live. (On the Free plan, an artifact stays with the conversation that created it.)

Designs, decks, and living documents

Claude has a dedicated way to make each of the most common work deliverables:

  • Claude Design creates visual work — landing pages, one-pagers, product mockups, interface prototypes. You can bring in your design system so drafts come back in your brand, and edit directly on the canvas: drag, resize, and align anything.
  • Claude Slides creates presentations. Share the notes, report, or conversation you already have, and Claude outlines, writes, and lays out every slide. You can edit any slide directly, add your own images, and present without leaving Claude — or export to PowerPoint or PDF when you're ready.
  • Claude Docs creates living documents: rich-text pages you and Claude write together. Claude drafts in front of you, asks clarifying questions, and explains its choices in comments. You and your colleagues can edit the same doc at the same time, and changes save as you go. Claude can also pull data from your connected tools into charts and diagrams right in the page. That data is a snapshot, not a live feed, so ask Claude to refresh it when you need the latest. Export to Google Docs or as a .docx file anytime.

All three work together in one conversation, and you can ask Claude to build one from another: "turn this doc into a deck," or "make a one-pager from this deck."

Artifacts on every plan

Not everything needs Claude Design, Claude Slides, or Claude Docs. Ask for a dashboard of your team's numbers, a tracker you update each week, a flowchart of your onboarding process, an interactive page, or working code, and Claude builds it as an artifact right in the conversation — on every plan, including Free.

Artifacts are different from Claude's file creation, which produces downloadable Word documents, Excel spreadsheets, PowerPoint presentations, and PDF files. The practical difference: an artifact opens and updates right in Claude and is shared by link, while file creation hands you a file to download and open in other apps.

Creating your first artifact

Creating an artifact is as simple as describing what you want. You can do that in any conversation with Claude (the composer's Output menu lets you pick a design, slides, or a doc), or start from the Artifacts tab, where you pick a design, a deck, or a doc and describe what you need.

For example, you might try the prompts below. The first three assume your plan includes the design, deck, and doc experiences and, on Team and Enterprise, that your admin has turned them on:

  • “Turn these meeting notes into a five-slide deck for my team meeting”
    Creates a deck you can edit slide by slide and present.
  • “Draft a one-page project brief for the onboarding revamp as a doc I can share with the team”
    Creates a living doc your team can edit with you.
  • “Design a landing page for a productivity app with a hero section and feature list”
    Creates a design on an editable canvas.
  • “Build an interactive dashboard that lets me input monthly expenses and see a breakdown”
    Creates an interactive dashboard, available on any plan.

When the artifact appears, you can copy or download it and keep working: everything stays editable.

Whatever you ask for, Claude uses the context it already has — the files you've shared, the conversation so far, your project knowledge, and your connected tools — so you don't have to feed it everything. If you've just worked through an analysis together, the deck starts from that thinking.

Working on an artifact

Once an artifact exists, you have three ways to change it, and you can mix them freely (editing directly and commenting are available for designs, decks, and docs):

  • Edit it directly. Type straight into a doc, edit any slide, or drag and resize elements on a design canvas. Your edits and Claude's can land side by side.
  • Comment for Claude. Leave a comment on the exact element, slide, or passage you want changed, and Claude makes the change there. In a doc, @-mention Claude in a comment and it replies explaining what it changed and why.
  • Just ask. Keep talking in the conversation and Claude takes the next pass on the artifact, showing you every change it makes.

Fixing a typo or nudging a logo yourself means you don't have to describe the change and wait for a rewrite. Note that editing directly, commenting, and changing sharing settings happen on desktop or web. On mobile, you can ask for an artifact in any conversation and open it full screen in the Artifacts tab.

Sharing your work

Your artifacts are private until you share them. For designs, decks, and docs, you can add people by name or email and choose whether each person can view, comment, or edit (docs offer only view and edit). You can also share a link with everyone in your organization. Anyone you share with needs a Claude account to open the artifact.

  • On Pro and Max plans, you can keep an artifact to yourself or share it with anyone who has the link, and you can publish a design or a deck as a public artifact. Only the artifact becomes public; your conversation stays private.
  • On Team and Enterprise plans, links stay inside your organization by default. Sharing outside the organization ("anyone with the link") is available only after an Owner or Primary Owner turns on External sharing in Organization settings > Artifacts.
  • On the Free plan, you can copy your work, download it, or publish it so anyone with the link can view it.
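
If it helps to see these sharing rules in one place, here is a minimal sketch that restates them as a lookup. It only models what this lesson describes. The names ROLES, can_share_with_anyone, and external_sharing_on are hypothetical and are not part of any Claude API.

```python
# Illustration only: all names here are hypothetical, not a Claude API.

# Permissions you can give a person, by artifact type.
ROLES = {
    "design": {"view", "comment", "edit"},
    "deck": {"view", "comment", "edit"},
    "doc": {"view", "edit"},
}


def can_share_with_anyone(plan, external_sharing_on=False):
    """Return True if an "anyone with the link" option is available."""
    if plan in ("free", "pro", "max"):
        return True
    if plan in ("team", "enterprise"):
        # Requires an Owner or Primary Owner to turn on External sharing.
        return external_sharing_on
    raise ValueError(f"unknown plan: {plan}")


print(can_share_with_anyone("team"))                            # False
print(can_share_with_anyone("team", external_sharing_on=True))  # True
print("comment" in ROLES["doc"])                                # False
```

Among these plans, only Team and Enterprise depend on an organization setting, so that is the first thing to check if an outside link isn't offered.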

When the work needs to leave Claude, export it. Artifacts export to files that match what you've made: a deck to .pptx or .pdf, a design to .pptx, .pdf, or .html, a doc to Google Docs or .docx. You can also copy or download any artifact directly from the artifact window.

Tips for getting the most from artifacts

Ask for the deliverable, not just the content. "Summarize our Q3 results" gets you a chat reply; "turn our Q3 results into a one-page doc for the leadership team" gets you an artifact you can share and keep working on.

Be specific about what you want. "Build a budget tracker" is good, but "Build a monthly budget tracker where I can input expenses by category, see a pie chart breakdown, and get a warning when I'm over budget" is better.
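
To see why the detailed prompt works better, here is a rough sketch of the logic it pins down: expenses grouped by category, percentage shares for the pie chart, and an over-budget warning. The function name, categories, and amounts are made up for illustration, and the artifact Claude builds may be structured quite differently.

```python
from collections import defaultdict


def summarize(expenses, budget):
    """Hypothetical helper: expenses is a list of (category, amount) pairs."""
    # "Input expenses by category": add up the amounts per category.
    totals = defaultdict(float)
    for category, amount in expenses:
        totals[category] += amount
    spent = sum(totals.values())

    # "Pie chart breakdown": each category's share of spending, in percent.
    shares = {c: 100 * a / spent for c, a in totals.items()} if spent else {}

    # "Warning when I'm over budget": a message only when spending exceeds it.
    warning = f"Over budget by {spent - budget:.2f}" if spent > budget else None
    return shares, warning


# Made-up sample data.
sample = [("rent", 1200), ("food", 300), ("food", 100), ("transit", 400)]
shares, warning = summarize(sample, budget=1800)
print(shares)   # {'rent': 60.0, 'food': 20.0, 'transit': 20.0}
print(warning)  # Over budget by 200.00
```

Each clause of the detailed prompt maps to one step. With only "build a budget tracker," Claude would have to guess all three.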

Describe the end user. Telling Claude who will use the artifact helps it make appropriate design choices. "This flowchart is for new employees" leads to different results than "This flowchart is for the engineering team."

Build on work you've already done. The best artifacts come at the end of a conversation, when Claude already understands the problem.

Refresh data when you need it current. Charts and diagrams embedded in a doc don't update on their own — when you want the latest numbers, ask Claude to pull fresh data from your connected tools and update the chart.
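
One way to picture this is a chart that keeps its own copy of the numbers. The sketch below is only a mental model, not how Claude Docs is implemented; ChartSnapshot and the sample figures are hypothetical.

```python
class ChartSnapshot:
    """Hypothetical model of a chart that holds a copy of its source data."""

    def __init__(self, fetch):
        self._fetch = fetch  # stands in for a connected tool
        self.data = {}
        self.refresh()

    def refresh(self):
        # Copy the current values; later source changes are not picked up.
        self.data = dict(self._fetch())


source = {"Q3": 120}  # made-up figure
chart = ChartSnapshot(lambda: source)

source["Q3"] = 150    # the connected tool now has a newer number
before = chart.data["Q3"]
chart.refresh()       # like asking Claude to pull fresh data
after = chart.data["Q3"]

print(before, after)  # 120 150
```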

Lesson reflection

Before moving on, consider:

  • What's the deliverable you most often build by hand — a status doc, a team deck, a one-pager — that could start as an artifact instead?
  • What recurring work could benefit from having an interactive artifact you can reuse?
  • Who would you share your next piece of work with, and what should they be able to do — view it, comment on it, or edit it with you?

What's next

In the next lesson, you'll learn about Skills — reusable instruction sets that teach Claude specialized workflows.