Getting better results

Lesson 3 (10 min)

In this lesson
By the end, you’ll be able to:
  • Recognize common challenges when starting out with AI and use troubleshooting techniques to overcome them
  • Define AI Fluency and know where to go to learn more about working with AI in a fluent way
  • Explain how to set up evals that show how Claude might perform on your unique workflows

Common challenges and how to fix them

As you start working with Claude, you'll likely encounter moments where the response isn't quite what you expected. This is normal—and it's an opportunity to refine your approach. Here are some of the most common challenges and how to address them.

| Challenge | What's happening | Try this |
| --- | --- | --- |
| Claude's response is too generic | Your prompt didn't include enough context about your specific situation | Add details about your audience, role, or constraints. Instead of "Write an email about the project delay," try "Write an email to our enterprise client explaining that the software integration will be delayed by two weeks. They've been patient so far but this is the second delay. Keep it professional but apologetic." |
| The response is too long (or too short) | Claude is guessing at appropriate length | Be explicit: "Give me a two-paragraph summary" or "Keep this under 100 words" or "I need a comprehensive analysis; length isn't a concern." |
| Claude didn't follow my format | Claude understood what you want but not how you want it presented | Show, don't just tell. Provide an example of the format, or describe the structure explicitly: "Use bullet points with bold headers for each section." |
| I got confident-sounding information that turned out to be wrong | Claude occasionally generates plausible but incorrect information, especially with specific facts or niche topics | For high-stakes work, verify key facts independently. Ask Claude to cite sources or indicate confidence level. Enable web search to ground responses in current information. |
| The tone isn't right | Claude defaults to helpful and professional, which may not match your needs | Describe the tone in plain language: "Make this more conversational" or "This should sound authoritative and formal." Provide an example of writing in the style you want. |

The iteration mindset

One of the most important shifts when working with Claude is recognizing that your first prompt rarely produces a perfect result—and that's okay. Think of your initial prompt as the start of a conversation, not a one-shot request.

Effective Claude users:

  • Treat first drafts as starting points. Review what Claude produces, identify what's working and what isn't, then refine.
  • Give specific feedback. "Make it shorter" is fine, but "Cut the first two paragraphs and make the conclusion more action-oriented" is better.
  • Know when to start fresh. If a conversation has gone off track, sometimes it's faster to open a new chat with a clearer prompt than to try to redirect.

What is AI Fluency?

AI Fluency is the ability to collaborate effectively with AI tools—not just knowing which buttons to click, but developing the judgment to use AI well across different situations.

The 4D Framework for AI Fluency, developed through research collaboration between Professor Rick Dakan (Ringling College of Art and Design) and Professor Joseph Feller (University College Cork), identifies four core competencies that, when combined, can help you make the most of your AI interactions:

  • Delegation: Deciding what work should be done by humans, what work should be done by AI, and how to distribute tasks between them. Includes understanding your goals and AI's capabilities, and making strategic choices about collaboration.
  • Description: Effectively communicating with AI systems. Includes clearly defining outputs, guiding AI processes, and specifying desired AI behaviors and interactions.
  • Discernment: Thoughtfully and critically evaluating AI outputs, processes, behaviors, and interactions. Includes assessing quality, accuracy, and appropriateness, and determining areas for improvement.
  • Diligence: Using AI responsibly and ethically. Includes making thoughtful choices about AI systems and interactions, maintaining transparency, and taking accountability for AI-assisted work.

You've already been practicing these skills throughout this course. The prompt framework from Lesson 2 (setting the stage, defining the task, specifying rules) is rooted in Description. The troubleshooting techniques above draw on Discernment and Diligence.

To learn more, check out our free AI Fluency course, which explores all four competencies in depth, with practical exercises and real-world applications.

Evaluating Claude for your workflows

As you start integrating Claude into more of your work, you might wonder: how do I know if Claude is actually good at this particular task?

This is where Discernment becomes essential. Evals (short for evaluations) are systematic ways to test how well Claude performs on the specific types of tasks that matter to you. Running them also develops your intuition for assessing Claude's outputs.

Why evals matter

Your work is unique. Claude might excel at drafting marketing copy but need more guidance for technical documentation in your specific domain. Running simple evals helps you:

  • Understand where Claude adds the most value in your workflow
  • Identify tasks where you'll need to provide more context or examples
  • Build confidence in Claude's outputs for recurring tasks

A simple eval approach

You don't need complex infrastructure to evaluate Claude. Here's a practical approach:

  1. Gather examples. Collect 5-10 examples of a task you do regularly—emails you've written, reports you've created, analyses you've done.
  2. Create test prompts. Write prompts that would generate similar outputs. Include the context you'd naturally have when doing this work.
  3. Compare outputs. Run your prompts and compare Claude's responses to your examples. Ask yourself:
    • Does Claude capture the key information?
    • Is the tone and style appropriate?
    • What's missing or could be improved?
  4. Refine your approach. Based on what you learn, adjust your prompts, add examples to show Claude what good looks like, or identify where human review is essential.
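
If you're comfortable with a little code, these four steps can be sketched in a few lines of Python. This is a minimal sketch, assuming you can list the key facts a good answer should mention. The names `EvalCase`, `missing_facts`, `run_eval`, and `get_response` are hypothetical, and `canned_response` is a made-up stand-in for however you actually collect Claude's reply (pasting it in by hand works fine).

```python
from dataclasses import dataclass


@dataclass
class EvalCase:
    """One test case. The class and its fields are hypothetical."""
    prompt: str           # step 2: the test prompt
    key_facts: list[str]  # step 1: facts taken from an example you wrote


def missing_facts(case, response):
    """Return the key facts that do not appear in the response."""
    text = response.lower()  # case-insensitive substring match
    return [fact for fact in case.key_facts if fact.lower() not in text]


def run_eval(cases, get_response):
    """Step 3: run every prompt and collect what each response missed."""
    return [missing_facts(case, get_response(case.prompt)) for case in cases]


def canned_response(prompt):
    # Assumption: a made-up reply standing in for Claude's actual output.
    return "We apologize: the software integration will be delayed by two weeks."


cases = [
    EvalCase(
        prompt="Write an email to our client about the integration delay.",
        key_facts=["integration", "two weeks", "second delay"],
    )
]
results = run_eval(cases, canned_response)
print(results)  # [['second delay']]
```

A keyword check like this only speaks to the first question (does Claude capture the key information?), and it will flag a fact that was phrased differently. Tone, style, and the refinements in step 4 still need your own judgment.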

Example: Using Claude for data analysis

In our last lesson, we dealt with data privacy and security—what you absolutely need to protect and how to do it. So now, let's talk about the question that's probably stopped you from using AI for data analysis in the first place: How can I trust the results?

Today's lesson is about the delegation diligence loop, specifically building confidence in AI's analytical capabilities for your specific work by systematically testing it against data you already understand. By doing this, you can better understand how AI will support your specific circumstances.

The process starts with delegation. Here's how this works. First, identify a specific analytical task you do regularly that you want to delegate to AI. Find past data where you already completed the analysis, and then work with AI to reproduce what you did, evaluating what works and what doesn't. Refine your approach and test again. If AI can match your known results, you know how to use it and trust it for similar future tasks. And if not, you've learned that this task is something you shouldn't delegate.

So let me show you what this looks like in practice, and then we'll talk through what to do if you're not that data savvy to begin with.

Meet Rio, the program director at Valley Veterans Services. Every quarter, he analyzes program attendance alongside employment outcomes, calculating participation rates, tracking monthly changes, and determining whether attendance correlates with job placement success. This analysis consistently takes him hours.
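
To make those three calculations concrete, here is a rough sketch of one way they could be computed. The function names and all of the numbers are made up for illustration, and using a Pearson correlation (with placement coded as 1 or 0) is an assumption; the lesson doesn't say which method Rio uses.

```python
from math import sqrt


def participation_rate(attended, offered):
    """Share of available session seats that were actually filled."""
    return attended / offered


def monthly_changes(rates):
    """Difference between each month's rate and the previous month's."""
    return [later - earlier for earlier, later in zip(rates, rates[1:])]


def pearson(xs, ys):
    """Pearson correlation coefficient (assumes neither list is constant)."""
    mean_x, mean_y = sum(xs) / len(xs), sum(ys) / len(ys)
    dx = [x - mean_x for x in xs]
    dy = [y - mean_y for y in ys]
    numerator = sum(a * b for a, b in zip(dx, dy))
    return numerator / sqrt(sum(a * a for a in dx) * sum(b * b for b in dy))


# Hypothetical quarter: seats filled out of 100 offered each month.
rates = [participation_rate(filled, 100) for filled in (60, 70, 65)]
changes = [round(change, 2) for change in monthly_changes(rates)]

# Hypothetical participants: attendance rate and placement (1 = placed).
attendance = [0.2, 0.4, 0.6, 0.8]
placed = [0, 0, 1, 1]
correlation = round(pearson(attendance, placed), 2)

print(changes)      # [0.1, -0.05]
print(correlation)  # 0.89
```

A value near 1 means higher attendance tends to go along with placement. It doesn't show that attendance causes placement, which is one reason the interpretation stays with a person.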

Considering delegation, Rio knows he wants to continue using the results of this analysis to improve his program. He wants to interpret the results himself, but he could do without the data cleaning and formula mayhem he usually finds himself in to do the actual analysis. So in order to test whether AI is appropriate in this scenario, he's going to evaluate it using last quarter's data. He knows exactly what this data showed after he analyzed it without AI, and he has the raw messy data from before he started. This is his test case.

Rio uploads the data and starts to work with AI, using description and discernment to perform his analysis. But each time AI responds, Rio checks the results against what he knows to be true and jots down potential gaps in AI's reasoning. Sometimes additional description helps AI get the outcome he's looking for. In these cases, Rio knows he has to include that kind of information for future data analysis tasks. Other times, Rio might find legitimate capability gaps. This is the delegation-diligence loop in action: Rio's diligence in evaluating the model's capabilities can change what he chooses to delegate to AI in the future.

His first attempt might look like: "I'm sharing attendance data and employment outcome data from our job training program last quarter. Please analyze the participation patterns across the three months and graph the correlations between attendance levels and employment success. I'm particularly interested in understanding whether consistent attendance predicts better job placement outcomes."

AI responds with a summary. But rather than taking it as fact, Rio checks it against his records and notes what's good and what's not. AI correctly identified the correlation between program attendance and job placement, but it missed a critical insight about the combined housing assistance and job placement program. So Rio refines his description, asking AI to try again but pay special attention to the program type. This time AI catches its mistake. So Rio notes that for future quarters, he'll need to specifically ask AI to consider program type when performing its analysis.
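
Why can program type matter so much? A single overall number can hide a large gap between groups. The small sketch here illustrates that effect with invented records; the program labels, the figures, and the `placement_by_program` helper are all hypothetical, not Rio's actual data or finding.

```python
from collections import defaultdict

# Hypothetical records: (program type, placed in a job?)
records = [
    ("job_only", True), ("job_only", False),
    ("job_only", False), ("job_only", False),
    ("housing_plus_job", True), ("housing_plus_job", True),
    ("housing_plus_job", True), ("housing_plus_job", False),
]


def placement_by_program(rows):
    """Placement rate computed separately for each program type."""
    groups = defaultdict(list)
    for program, placed in rows:
        groups[program].append(placed)
    # True counts as 1 and False as 0, so sum / len gives the rate.
    return {name: sum(flags) / len(flags) for name, flags in groups.items()}


overall = sum(placed for _, placed in records) / len(records)
by_program = placement_by_program(records)

print(overall)     # 0.5
print(by_program)  # {'job_only': 0.25, 'housing_plus_job': 0.75}
```

In this made-up case, the overall rate is accurate but says nothing about the difference between the two programs. You only see it if you ask for the breakdown.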

Then he asks for something harder: "Can you also look at this based on when participants enrolled?" AI responds, and Rio observes that even though it wasn't given the enrollment data, AI could help extract it. He makes a note to cross-reference these results later on.

By going through this process, Rio has systematically validated what AI can and can't do for his quarterly reporting. He's learned that with the right description, AI can accurately reproduce the analysis he used to do manually. But he's also identified clear limitations and areas for follow-up. AI needs enrollment dates in the data to do cohort analysis; otherwise it'll try to infer them, which he doesn't want. And most importantly, Rio now has a tested approach that he can confidently use with this quarter's data and clear notes about what information he needs to include and what context he still needs to add himself.
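
One way to act on a note like "enrollment dates must be in the data" is to check for them before any cohort analysis runs. This is a minimal sketch, assuming a hypothetical `enrolled_on` field holding dates written as YYYY-MM-DD and cohorts defined by enrollment month; the rows are invented.

```python
from collections import Counter
from datetime import date


def cohort_sizes(rows):
    """Count participants per enrollment month, refusing to guess dates."""
    # Assumption: each row is a dict with an "enrolled_on" ISO date string.
    missing = [i for i, row in enumerate(rows) if not row.get("enrolled_on")]
    if missing:
        raise ValueError(f"Rows missing an enrollment date: {missing}")
    months = (
        date.fromisoformat(row["enrolled_on"]).strftime("%Y-%m") for row in rows
    )
    return dict(Counter(months))


# Hypothetical participants.
rows = [
    {"id": 1, "enrolled_on": "2024-01-08"},
    {"id": 2, "enrolled_on": "2024-01-22"},
    {"id": 3, "enrolled_on": "2024-02-05"},
]
print(cohort_sizes(rows))  # {'2024-01': 2, '2024-02': 1}
```

Stopping with an error is deliberate: it surfaces the gap so you can fill in the real dates instead of letting inferred ones slip into the report.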

When Rio uses this validated approach with new data, his diligence continues. He'll check whether numbers make sense based on what he knows about his programs. He'll take accountability for the final report, and he'll be transparent about AI's role if asked. But now he's working from validated confidence, not guesswork.

So here's the framework. Identify a specific analytical task that you want to delegate. Be precise about what you need. Then find past data where you already completed that analysis. You need the right answers to evaluate whether AI can arrive at them. Work with AI to reproduce your past analysis and systematically evaluate the results. What did AI produce? How did it approach the task? How did it communicate findings? Identify gaps, refine your delegation, and then test again. If you can validate that AI produces correct results, you've built an approach that you can confidently use on new data. But if you can't get there after several refinements, you've learned that this isn't a task you should delegate.
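
The test, refine, and retest cycle can be sketched as a loop. This is one possible reading of the framework rather than an official implementation: every name is hypothetical, the three-round limit and 0.01 tolerance are assumptions, and `fake_analysis` simply imitates an AI that reports a metric only when asked for it.

```python
from math import isclose


def find_gaps(known, produced, tol=0.01):
    """Metrics that are missing or differ from your known answers."""
    return [
        name for name, value in known.items()
        if name not in produced or not isclose(produced[name], value, abs_tol=tol)
    ]


def validate_delegation(prompt, known, run_analysis, refine, max_rounds=3):
    """Return a validated prompt, or None if the task should stay with you."""
    for _ in range(max_rounds):  # assumption: "several refinements" = 3 rounds
        gaps = find_gaps(known, run_analysis(prompt))
        if not gaps:
            return prompt  # results match the analysis you already trust
        prompt = refine(prompt, gaps)
    return None


def fake_analysis(prompt):
    # Made-up stand-in for AI output; the numbers are illustrative only.
    result = {"overall_rate": 0.5}
    if "combined_program_rate" in prompt:
        result["combined_program_rate"] = 0.75
    return result


def add_missing_metrics(prompt, gaps):
    # Simplest possible refinement: name the metrics that were off.
    return f"{prompt} Also report: {', '.join(gaps)}."


known = {"overall_rate": 0.5, "combined_program_rate": 0.75}
validated = validate_delegation(
    "Analyze placement rates.", known, fake_analysis, add_missing_metrics
)
print(validated)  # Analyze placement rates. Also report: combined_program_rate.
```

Both outcomes are useful. A returned prompt is an approach you can reuse on new data, and `None` tells you to keep the task for yourself. In practice, you do the refining by reading the response and rewriting your description.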

So this is all great, but what if you're not very comfortable with the data to begin with and wouldn't be able to spot those process gaps yourself? AI can also be a useful tool to brainstorm and implement solutions you might not have thought of on your own. Because AI models are uniquely good at coding, they can help with things like writing Excel formulas, reformatting messy data, and more. In these cases, you can simply bring your question or idea to AI and specifically ask for help understanding what a solution could look like, just like how you would work with a data analyst on your team. As you work with AI, just keep asking for clarifications and explanations so that you can follow the process and understand the final output.
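
As a taste of what "reformatting messy data" can look like, here is a small sketch of the kind of cleanup script you might build with AI's help. The column names, the sample rows, and the yes/no mapping are all assumptions made up for illustration.

```python
import csv
import io

# Hypothetical export with stray spaces and inconsistent spellings.
RAW = """name,attended
 ana ,Y
BEN,yes
Ana,no
cole,?
"""

# Assumption: these are the only spellings we trust as a clear yes or no.
ANSWERS = {"y": True, "yes": True, "n": False, "no": False}


def clean(text):
    """Normalize names and attendance; unrecognized values become None."""
    reader = csv.DictReader(io.StringIO(text))
    return [
        (row["name"].strip().title(), ANSWERS.get(row["attended"].strip().lower()))
        for row in reader
    ]


cleaned = clean(RAW)
print(cleaned)  # [('Ana', True), ('Ben', True), ('Ana', False), ('Cole', None)]
```

Leaving the unclear "?" as `None` keeps it visible for you to resolve. A good follow-up question for AI is exactly this one: "What did you do with values you didn't recognize?"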

Just remember, validation builds confidence, but it doesn't eliminate responsibility. You're still accountable for checking that these results make sense and being transparent about AI's role in your analysis process.

This testing works for any analytical task you're considering: donor analysis, budget forecasting, survey synthesis, outcome tracking. Test first, validate what works, then apply with more confidence, or learn what you shouldn't delegate at all.

In our next lesson, we'll look at workflow augmentation and how to apply these same principles when AI handles routine tasks on your behalf.

The video above is taken from our AI Fluency for nonprofits course, but the example is relevant for anyone using AI to work with data. To evaluate how Claude might work with your data:

  • Find a dataset you've manually analyzed
  • Create prompts that ask Claude to do the analysis on your behalf
  • Compare Claude's results to your originals
  • Note patterns and refine your prompt accordingly (for example, Claude might get the numbers right but miss the overall trends)
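
The comparison step is easier to learn from if you score the numbers and the overall pattern separately. This is a minimal sketch under simple assumptions: the pattern is just a trend direction from first value to last, the tolerance is 0.01, and the function names and figures are hypothetical.

```python
def trend(values, tol=0.01):
    """Label the direction from the first value to the last."""
    change = values[-1] - values[0]
    if abs(change) <= tol:
        return "flat"
    return "rising" if change > 0 else "falling"


def compare(mine, claude_numbers, claude_trend, tol=0.01):
    """Score the numbers and the stated pattern independently."""
    numbers_match = len(mine) == len(claude_numbers) and all(
        abs(a - b) <= tol for a, b in zip(mine, claude_numbers)
    )
    return {
        "numbers_match": numbers_match,
        "pattern_match": trend(mine, tol) == claude_trend,
    }


# Made-up monthly rates: the numbers agree, but the summary said "flat".
report = compare([0.60, 0.66, 0.71], [0.60, 0.66, 0.71], claude_trend="flat")
print(report)  # {'numbers_match': True, 'pattern_match': False}
```

A result like this one suggests the calculations are fine and the prompt should ask explicitly for month-over-month trends.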

This kind of lightweight evaluation helps you develop intuition for how to work with Claude on tasks that matter to you—and where to focus your review and refinement energy.

Lesson reflection

Before moving on, consider:

  • Which of the common challenges have you already encountered? What techniques might you try next time?
  • Where in your work would a simple eval help you understand if Claude is a good fit for a recurring task?
  • How might the 4D Framework help you think about your collaboration with Claude?

What's next

In the next lesson, you'll explore the Claude desktop app and the three ways you'll work with Claude there: talking turn by turn (Chat), handing work off (Cowork), and building software (Claude Code).