Introduction to projects

Lesson 5 · 15 min

In this lesson

By the end, you’ll be able to:

  • Explain what projects are and when to use them
  • Create a new project with a name, description, and visibility settings
  • Add documents and files to your project's knowledge base
  • Write effective project instructions to guide Claude's behavior
  • Share projects with teammates (Claude for Work users on Team and Enterprise plans)

Video

Introduction to projects

What are projects, and how do they improve working with Claude? With projects, Claude users can create self-contained environments with their own chat histories, knowledge bases, and customized settings. We'll cover what projects are, what they're used for, how to create them, and some advanced features.

Let's talk about a few key features of projects. Project knowledge improves Claude's understanding by letting you upload relevant documents to each project. Every time you chat with Claude inside a project, this knowledge is automatically considered alongside your prompt. That context enables Claude to deliver more informed, project-specific responses that align with your team's goals, terminology, and background.

Projects can also hold large amounts of content without running into context limits. Projects with lots of information are automatically processed using retrieval-augmented generation (RAG), which lets Claude draw on more material to help you.

When setting up a project, you can define project instructions to further tailor Claude's responses. Like project knowledge, these are considered every time you chat with Claude, so they're a good place to guide the way Claude responds. For example, you can ask Claude to use a more formal tone, or to answer questions from a specific perspective or for a specific industry.

If you're on a Claude for Work plan, you can share projects with other members of your organization to collaborate and share knowledge. For example, a brand team can create a project with voice and tone guidelines so that anyone at their company can write like a marketer.

Okay, let's get started by creating your first project in three simple steps. First, click New Project and give it a name. Next, describe your project and what you hope to achieve, for example: "I would like to make brand guidelines to write a series of case study blogs for my flower business." Finally, click Create Project.

To the right of the project title, you'll see a few menu items. You can star the project for quicker access, edit its details, or archive or delete it.

Choose the visibility for your project: private for personal use, or public for team collaboration. From here, give Claude relevant instructions and information for the chats within the project. These will work alongside your user preferences and the selected style.

Click Instructions to define how Claude should respond. Here you can specify tone, expertise level, response style, and desired outcomes, or simply give more context on what you're trying to achieve with this project. For instance: "When providing the brand guidelines, explain the thought process and highlight tone and brand application." When you're done, click Save Instructions. These instructions will apply to every chat in the project.

You'll find the files menu on the right side of your project's main page. Click the plus button to add content to the project. You can upload PDFs, documents, CSVs, and text files, or connect to Google Drive. Claude will process anything you add here and use it as context across all of your chats within the project.

For example, if you are creating new brand guidelines for a specific client, you can upload their existing branded materials, and Claude will reference those files in its responses. Note that context is not shared between separate chats within a project unless the information is added to the project knowledge base.

When your project knowledge approaches the context window limit, Claude automatically enables RAG mode to expand your project's capacity.

Once your project is set up, you can start chats with Claude inside it. Our other videos cover best practices for chatting with Claude. You can also make chats public so teammates can view and build on your work.

Three permission levels control who can do what in your projects. "Can view" members can view project contents, access knowledge, and chat, but can't make changes. Think read-only access with discussion rights. "Can edit" members have full collaboration power: they can modify instructions, update knowledge, manage members, and actively contribute to the project. Project creators control everything, including who sees the project. They can share with specific people or make private projects visible to the entire organization. The right permissions keep your project secure while enabling smooth collaboration, so pick the options that work best for your team.

Here are some of Claude's collaboration features. Check out the Shared with Me tab to easily find projects that others have shared with you. You will receive email notifications when someone shares a project with you. And project creators can modify permissions or remove access as needed. Multiple members can contribute documents, create chats, and work together within the same project environment, making projects ideal for team collaboration.

Sometimes you need to use content without adding it to your project's knowledge base. No problem. Simply upload it during the conversation and it stays separate from your project knowledge. It's a perfect way to share context or examples without cluttering the knowledge base.

Here are some examples of projects you can create. You can bring a new product to market, such as an eco-friendly water bottle, and manage its development from ideation to launch. A project keeps all product-related information in one place, lets you use Claude for creative ideation, and helps you track how the design evolves. Claude can also streamline content creation by generating ideas, providing writing assistance, and maintaining consistency across platforms.

You can design and develop an educational course like Anthropic's AI Fluency coursework. In projects, you can organize course materials, use Claude to help explain complex concepts, and iteratively improve the course content.

You can create a project to track, analyze, and plan your personal finances against your goals and budget. With all your financial information in one secure place, Claude can analyze spending patterns and help with financial calculations and planning.

Or you can plan and manage a home renovation, like updating a kitchen. Centralize all project information, use Claude to help with design ideas and budget calculations, and keep track of all decisions and communications.

These examples demonstrate the flexibility of what can be done with projects in Claude. Whether you're working on professional tasks, personal goals, or collaborative efforts, projects can help you organize information, generate ideas, and streamline your work process. Remember, you can customize each project to fit your specific needs and workflow. For more information on getting started with projects, check out our Help Center article.

The "selected style" this video mentions came from the "Use style" menu, which has since been deprecated. Skills, covered later in this course, now do that job. The video also shows an earlier project page: you now pin a project instead of starring it, and you should follow the steps below where they differ from the video.

Key takeaways

  • Projects are self-contained workspaces with their own memory, chat histories, knowledge bases, and customized instructions. Think of them as dedicated environments for specific work streams.
  • Project knowledge enhances Claude's understanding by letting you upload relevant documents that Claude references across all chats within that project. No more re-uploading the same files each time.
  • Project instructions guide Claude's behavior. You can specify tone, expertise level, response style, and more, and these instructions apply to every conversation within the project.
  • Projects scale automatically. When your knowledge base approaches context limits, Claude switches to searching your project knowledge and pulling in only what's relevant, expanding capacity by up to 10x while maintaining response quality.
  • For Claude for Work users, projects enable collaboration. Share projects with teammates so everyone benefits from the same context, instructions, and accumulated knowledge.

What are projects?

Projects are self-contained workspaces with their own chat histories, knowledge bases, and instructions. They are ideal for storing knowledge Claude should reference, organizing related chats around a specific topic or work area, and collaborating with team members who need the same shared context.

When to use projects

Projects are most valuable for ongoing work rather than one-off questions. Consider creating a project when you have a workflow with:

  • Reference materials you'll use repeatedly (meeting notes, survey results, reports, historical data, etc.)
  • Consistent requirements for how Claude should respond (always use formal language, always cite sources, always follow our template)
  • Team collaboration needs where multiple people should work from the same foundation

Creating your first project

Setting up a project takes just a few minutes. Here's how to get started:

Step 1: Set up your project

  1. Hover over the left sidebar and click "Projects," or go straight to your projects page
  2. Click "+ New Project" in the upper right corner
  3. Give your project a descriptive name (e.g., "Q4 Marketing Campaign" or "Product Documentation")
  4. Add a brief description of what you're working on. While Claude doesn't see this description directly, it helps you and your teammates understand the project's purpose.
  5. Choose your visibility settings: keep it private or share with your organization (for Claude for Work users)

Step 2: Add project instructions

Project instructions tell Claude how to behave across all conversations in this project. Click "Add" or "+" next to "Instructions" to open the instructions panel.

Good project instructions typically include:

  • Context about what you're working on: "This project is for creating marketing content for our B2B software product."
  • Process instructions: "First consider a blog structure that will entice this audience, then write the draft."
  • Tone and style preferences: "Use a professional but conversational tone. Avoid jargon when possible."
  • Specific requirements: "Always include a call-to-action at the end of marketing copy."

Once you've written your instructions, click "Save instructions." These will apply to every chat in this project and work alongside any user preferences you've set.

You can also use project instructions to automate workflows. For example: "When I upload a meeting transcript, create a structured summary using this template." Think of instructions as programming Claude's behavior for this project.
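
If you reuse the same structure across projects, it can help to draft your instructions as labeled sections. Here is a minimal Python sketch that combines the sample instructions from this step into one block of text you could paste into the instructions panel. The build_instructions helper and the section labels are hypothetical. Claude accepts free-form instructions, so this layout is only one option.

```python
# Hypothetical helper, not a Claude feature: it only formats plain text.
def build_instructions(sections: dict[str, str]) -> str:
    """Join labeled sections into one block, skipping any left blank."""
    return "\n\n".join(
        f"{label}:\n{text.strip()}"
        for label, text in sections.items()
        if text.strip()
    )


# Assumption: these section labels are our own naming choice.
instructions = build_instructions({
    "Context": "This project is for creating marketing content "
               "for our B2B software product.",
    "Process": "First consider a blog structure that will entice "
               "this audience, then write the draft.",
    "Tone and style": "Use a professional but conversational tone. "
                      "Avoid jargon when possible.",
    "Requirements": "Always include a call-to-action at the end "
                    "of marketing copy.",
    "Workflow": "When I upload a meeting transcript, create a "
                "structured summary using this template.",
})

print(instructions)
```

A rule that mentions "this template" only makes sense if the template is available to Claude, so include it in the instructions or upload it to the knowledge base.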

Step 3: Build your knowledge base

Your project's knowledge base is where you upload documents that Claude should reference. You'll find it on the right side of your project's main page, under "Context" or "Files."

Click "Add" or "+" there to add content. You can upload various file types including PDF, DOCX, CSV, TXT, HTML, and more. You can add Google Drive files from this menu once you've connected Drive, and only in private projects. The "Connecting your tools" lesson shows how to connect a service like Drive. On Team and Enterprise plans, an Owner has to enable it first.

What to upload:

  • Reference documents (brand guidelines, style guides, templates)
  • Background materials (research reports, meeting notes, requirements docs)
  • Examples of work you want Claude to emulate
  • Technical documentation or specifications

How projects handle large knowledge bases

You might wonder what happens when you upload a lot of content. Projects scale automatically through a process called retrieval-augmented generation (RAG). At a high level, Claude finds and uses the most relevant parts of your uploaded documents when answering, without you needing to tell it which file to look at.

When your project knowledge approaches the context window limit, Claude stops loading everything at once and instead searches your project's files, retrieving only what's relevant to your question. This expands your project's capacity by up to 10x while maintaining response quality.

You may see a visual indicator when your project is RAG-enabled, but the experience should feel the same: you can still upload documents, chat with Claude, and get context-aware responses.
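
To make the switch between the two modes concrete, here is a toy Python sketch: load every file while the knowledge base fits, and retrieve only relevant files once it doesn't. This is not how Claude is implemented. The select_context function, the sample files, and the budgets are hypothetical. The sketch counts words instead of tokens, picks whole files instead of passages, and uses simple keyword overlap as a stand-in for real search.

```python
import re


def words(text: str) -> list[str]:
    """Split text into lowercase alphanumeric words."""
    return re.findall(r"[a-z0-9]+", text.lower())


# Hypothetical function: the budget is measured in words, not tokens.
def select_context(files: dict[str, str], question: str, budget: int) -> list[str]:
    """Return the names of the files to load for this question."""
    # Small knowledge base: everything fits, so load it all.
    if sum(len(words(text)) for text in files.values()) <= budget:
        return list(files)

    # Large knowledge base: rank files by words shared with the question.
    # Assumption: keyword overlap stands in for a real retrieval method.
    query = set(words(question))

    def score(name: str) -> int:
        return len(query & set(words(name + " " + files[name])))

    selected, used = [], 0
    for name in sorted(files, key=score, reverse=True):
        size = len(words(files[name]))
        # Keep only files that match the question and still fit the budget.
        if score(name) > 0 and used + size <= budget:
            selected.append(name)
            used += size
    return selected


# Hypothetical knowledge base (20 words in total).
files = {
    "brand-guide.txt": "Use a professional but conversational tone.",
    "Q3-report.txt": "Top customer concerns were pricing and onboarding time.",
    "venue-contract.txt": "Venue deposit is due in March.",
}
question = "What were the top customer concerns?"

print(select_context(files, question, budget=100))  # all three files
print(select_context(files, question, budget=10))   # ['Q3-report.txt']
```

The question is the same in both calls. Only the selection step changes, which mirrors why a RAG-enabled project should feel the same to use.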

Working within your project

Once your project is set up, you can start chatting with Claude. Each conversation within the project automatically has access to your knowledge base and follows your project instructions.
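
One way to picture this is as two scopes: instructions and knowledge belong to the project, while files uploaded during a conversation belong only to that chat. The Python sketch below models that distinction. The Project and Chat classes and the file names are hypothetical, not part of any Claude API.

```python
from dataclasses import dataclass, field


# Hypothetical model for illustration only.
@dataclass
class Project:
    instructions: str
    knowledge: list[str] = field(default_factory=list)  # shared by all chats


@dataclass
class Chat:
    project: Project
    attachments: list[str] = field(default_factory=list)  # this chat only

    def visible_files(self) -> list[str]:
        """Project knowledge plus anything uploaded in this chat."""
        return self.project.knowledge + self.attachments


project = Project("Use a formal tone.", ["brand-guide.pdf"])
first, second = Chat(project), Chat(project)

# Uploading during a conversation leaves the knowledge base unchanged.
first.attachments.append("draft.docx")

print(first.visible_files())   # ['brand-guide.pdf', 'draft.docx']
print(second.visible_files())  # ['brand-guide.pdf']
```

If every chat needs a file, add it to the knowledge base. If only one conversation needs it, upload it in that chat.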

Collaboration features

On Claude for Work (Team and Enterprise) plans, you can share projects so teammates work from the same knowledge and instructions.

Permission levels

A shared project has three permission levels:

  1. Can view: Members can see project contents, access knowledge, and chat, but can't make changes. Think of this as read-only access with discussion rights.
  2. Can edit: Members have full collaboration power. They can modify instructions, update knowledge, manage other members, and actively contribute to the project.
  3. Owner: Project creators control everything, including who sees the project. They can share with specific people or make projects visible to the entire organization.
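
The three levels can be sketched as nested sets of actions, assuming each level includes everything the one before it allows. The action names and the allowed function in this Python example are hypothetical labels for the descriptions above, not settings you'll find in Claude.

```python
# Hypothetical action names that paraphrase the three permission levels.
VIEW = {"see_contents", "access_knowledge", "chat"}
# Assumption: each level is a superset of the previous one.
EDIT = VIEW | {"modify_instructions", "update_knowledge", "manage_members"}
OWNER = EDIT | {"set_visibility"}

PERMISSIONS = {"Can view": VIEW, "Can edit": EDIT, "Owner": OWNER}


def allowed(level: str, action: str) -> bool:
    """Return True if the level permits the action; unknown levels get nothing."""
    return action in PERMISSIONS.get(level, set())


print(allowed("Can view", "chat"))              # True
print(allowed("Can view", "update_knowledge"))  # False
print(allowed("Can edit", "set_visibility"))    # False
```

A reasonable default is the lowest level that covers what a teammate needs: someone who only asks questions about the project's documents can do so with "Can view."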

Sharing your project

To share a project:

  • Open the project you want to share
  • Click the "Share" button to the right of the project name
  • Add individual members by name or email, or paste a list of email addresses to share in bulk (the project will show up in their "Shared with you" section)
  • Or, share with "Everyone at [your organization]" to make your project discoverable in the "Organization" tab

Team members will receive email notifications when you share a project with them, and they can find shared projects in their "Shared with you" tab.

Example projects to inspire you

Not sure where to start? Here are some common project types across different functions:

  • Q4 product launch: Upload your product specs, competitive analysis, and messaging brainstorming notes. Claude will have this context top of mind for any inquiry or document draft.
  • Research support: Centralize your competitive review, user research data, and customer feedback. Claude can help you synthesize sources, draft reports, and maintain consistency across recommendations.
  • Client account hub: Keep your client's brand guidelines, past deliverables, and communication history in one place. Set instructions so Claude matches their tone and references their specific context when creating proposals or reports.
  • Event planning workspace: Upload venue contracts, speaker bios, and attendee data. Claude can help generate run-of-show documents, attendee communications, and post-event reports that stay consistent with your event's theme.
  • Job description generator: Gather past job descriptions, team charters, and internal headcount request docs. Work with Claude to draft job descriptions that reflect your team's actual work and culture.

Best practices for projects

To get the most out of projects:

  • Start focused, then expand. Begin with a specific use case rather than trying to create one project for everything. You can always add more content as you go.
  • Keep your knowledge base current. Outdated documents can lead to outdated responses. Review and update your project knowledge periodically.
  • Write clear instructions. Be specific about what you want. Vague instructions lead to inconsistent results.
  • Name your documents descriptively. Choose "Q4-2025-Sales-Report.pdf" over "report.pdf" and keep related files in the same project, which helps Claude draw connections between them.
  • Reference documents by name. When asking questions, you can mention specific documents to help Claude focus its search: "Based on our Q3 report, what were the top customer concerns?"
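
Two of these practices, descriptive names and current documents, are easy to check before you upload. This Python sketch flags files that may need attention. The review function, the list of generic names, the 180-day cutoff, and the dates are all assumptions to adjust for your own work.

```python
from datetime import date, timedelta
from pathlib import PurePath

# Assumptions: these names count as vague, and 180 days counts as stale.
GENERIC_NAMES = {"report", "notes", "document", "draft", "untitled"}
MAX_AGE = timedelta(days=180)


# Hypothetical helper: takes file names mapped to their last-updated dates.
def review(files: dict[str, date], today: date) -> dict[str, list[str]]:
    """Return the issues found for each file, omitting files with none."""
    issues = {}
    for name, updated in files.items():
        found = []
        # Compare the name without its extension against the generic list.
        if PurePath(name).stem.lower() in GENERIC_NAMES:
            found.append("vague name")
        if today - updated > MAX_AGE:
            found.append("may be outdated")
        if found:
            issues[name] = found
    return issues


# Hypothetical dates for illustration.
result = review(
    {
        "Q4-2025-Sales-Report.pdf": date(2026, 1, 5),
        "report.pdf": date(2025, 3, 1),
    },
    today=date(2026, 1, 15),
)
print(result)  # {'report.pdf': ['vague name', 'may be outdated']}
```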

Lesson reflection

Before moving on, consider:

  • What ongoing work could benefit from having a dedicated project with persistent context?
  • Which documents would you otherwise re-upload or re-explain to Claude on a regular basis?
  • If you're on a team, are there projects that would benefit from shared knowledge and instructions?

What's next

In the next lesson, we'll learn about artifacts: the designs, decks, documents, and interactive pages Claude builds with you, saved so you can keep editing and sharing them.

For more information on getting started with projects, visit the Anthropic Help Center.