Orientation

Lesson · 5 min

In this lesson

By the end, you’ll be able to:
  • Explain how this course can help you do more with Claude.
  • Set a goal for what you want to do with Claude.

Where do you start with Claude?

When you open Claude, you see an empty box. You could type almost anything, so what do you say? And then there are all those other... things you keep hearing about: connectors, artifacts, projects, skills. What are they, and what do they do?

Whatever brought you here, Claude 101 can help you answer those questions: you'll learn what Claude is and how to collaborate with it effectively on the goals that matter to you.

Watch a short welcome from Anthropic's education team.

Welcome to Claude 101 · 3 min

Think about all the plates you have spinning right now. At work, maybe you’re leading a project whose scope keeps growing, and you still have to get through today’s inbox. At home, maybe you’re planning a cross-country move, and you still have to figure out dinner tonight. Your plates might look different, but I bet the feeling is familiar. You care about all of it, big and small, and you want to do it well.

And if you’re here, you’re probably curious about how AI could help. Maybe you’ve never tried it, but a friend showed you something they made, and you want to know how they did it. Maybe you’re just getting started, and you want to know how it can help you with your work. Or maybe you’ve used Claude for a while, and you have the feeling you’re only scratching the surface. Wherever you’re starting from, you’re in the right place.

Welcome to Claude 101. I’m Kyra, and I’m on the education team at Anthropic, the company that makes Claude. Claude is an AI assistant you chat with that helps you do your best work. Claude can be a collaborator to support you on the things you care about.

Take that project at work. With Claude, you can pull in data from the tools your team uses so you can see what to prioritize and narrow the scope. You can create visualizations to work through the parts that just aren’t clicking. Or you can come back to different pieces of the project, picking up right where you left off, and build your new ideas into something you’re proud to share.

And that’s just one of your plates. You can bring Claude the others, too. Sorting out what matters in today’s inbox. Building a timeline for that cross-country move. Or planning a week of dinners that will satisfy a household full of picky eaters. Or something else entirely, like getting personalized help with a challenging class you’re trying to ace. Or finding a business idea to finally get that dream in motion.

Collaborating with Claude to do your best work is something you can learn. And that’s what Claude 101 is all about.

To help you get there, every lesson has a video that brings the concepts to life and a written lesson to continue to work through the ideas. And here’s my favorite part. When you’re signed in, you can work with Claude right on the lesson page to help you get more out of what you’re learning. You’ll be learning about Claude by working with Claude. So from the very first lesson, you’ll see for yourself what it can do.

By the end of the course, you’ll understand what Claude is, what it can do, and how to work with it, whether that’s directly in Claude or in the tools you already use. So when you look back at all those plates you have spinning, you’ll know which ones to bring to Claude and how to collaborate with it to do your best work.

Finally, a word of advice. Take this at your own pace. You can always go through the course in one sitting. But feel free to take your time. Let an idea sink in. Try it on your own work. Ask Claude about it. Then move on when you’re ready. And with that, let’s get started.

Here's what to keep in mind from the video as you start the course:

  • Claude is an AI assistant that can collaborate with you on what you care about, at work and at home.
  • You can learn to collaborate better with Claude, whether you're new to AI or already use it.
  • Each lesson gives you a video and a written lesson, with Claude on the page to help you work through the ideas (when you're signed in).
  • You can go through the course at your own pace.

What do you want Claude's help with?

It's easier to fill that empty box when you know what you want to do.

What's next

You now know how this course can help you do more with Claude. The next lesson takes the first step: it shows you what Claude is and what it means to collaborate with it.