Other ways to work with Claude

Lesson 12 · 15 min

In this lesson

By the end, you’ll be able to:

  • Understand when to use Claude Code, Claude Tag, Claude Design, Claude for Microsoft 365, and Claude in Chrome

As we mentioned at the start of this course, Claude is an intelligence. Claude.ai is just one way of working with it.

Claude is also available in several specialized tools designed to meet you where you already work. This lesson introduces those tools and the workflows each one suits best.

Claude Code

Claude Code is an agentic coding tool that works where you do: in your terminal, IDE, browser, or even Slack. It understands your codebase, executes commands, and handles entire development workflows from natural-language instructions.

When to use Claude Code:

  • You want to build features by describing what you need in plain English, and have Claude write the code, run tests, and create commits
  • You need to debug issues by pasting error messages and having Claude analyze your codebase to identify and fix problems
  • You're navigating an unfamiliar codebase and want to ask questions about how different parts work together
  • You want to automate tedious tasks like fixing lint errors, resolving merge conflicts, or writing release notes
  • You prefer working in your terminal alongside your existing IDE and development tools rather than switching to a separate interface
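
To make the debugging use case concrete, here is a minimal sketch of handing an error message to Claude Code from a script instead of pasting it by hand. It assumes the CLI is installed as `claude` and that its `-p` flag prints a single response and exits; check both against your installed version. The function names and prompt wording are hypothetical.

```python
import subprocess


def build_debug_command(error_text: str) -> list[str]:
    """Hypothetical helper: build the argument list for a one-shot debugging request."""
    prompt = (
        "Find the likely cause of this error in the codebase "
        "and propose a fix:\n\n" + error_text.strip()
    )
    # Assumption: the CLI is named `claude` and `-p` answers once, then exits.
    return ["claude", "-p", prompt]


def ask_about_error(error_text: str, repo_dir: str) -> str:
    """Hypothetical helper: run the request inside repo_dir and return the reply."""
    result = subprocess.run(
        build_debug_command(error_text),
        cwd=repo_dir,         # run from the project folder being debugged
        capture_output=True,  # collect stdout and stderr instead of printing them
        text=True,            # decode the output as str rather than bytes
        check=True,           # raise CalledProcessError on a nonzero exit code
    )
    return result.stdout
```

Passing the command as a list, rather than as one shell string, means quotes or special characters in the error message reach the CLI unchanged. A call might look like `ask_about_error(traceback_text, "my-project")`, where both arguments are placeholders for your own error text and project folder.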

Claude Tag

Claude Tag brings Claude directly into Slack, so you can get help in channels and threads or bring Slack context into your Claude conversations. To start, just tag Claude in any thread.

When to use Claude Tag:

  • You want to draft responses to messages, summarize lengthy threads, or break down complex discussions without leaving Slack
  • You need to prepare for meetings by having Claude pull together relevant conversations and shared documents from your workspace
  • You're onboarding to a new team and want help understanding ongoing projects by reviewing channel history
  • You want to hand off coding tasks directly from a bug report or feature discussion: tag Claude and it can spin up a Claude Code session using the surrounding context
  • You need quick answers about industry trends, technical concepts, or company information during a conversation

Claude Design

Claude Design turns ideas into working interfaces. Describe what you want in plain language, or start from a sketch or screenshot, and Claude builds an interactive prototype as an artifact you can edit directly, share with your team, or hand to Claude Code to build. It works inside any conversation with Claude and in the Artifacts tab, and it's also available as a dedicated space at claude.ai/design.

When to use Claude Design:

  • You want to go from a written brief, sketch, or reference screenshot to a working UI prototype without writing code
  • You're exploring design directions and want to generate and compare several variations quickly
  • You need to iterate on layout, copy, or interactions without editing markup, whether on the canvas, with a comment, or by asking Claude (the "Creating with artifacts" lesson covers the mechanics)
  • You want a prototype that uses your team's design system, so what you hand off matches what engineering will build

Claude for Excel

Claude for Excel brings Claude directly into Microsoft Excel through a sidebar, allowing you to analyze, understand, and modify spreadsheets through conversation.

When to use Claude for Excel:

  • You're working with a complex multi-tab workbook and want to understand how specific formulas or calculation flows work across sheets
  • You need to update assumptions or inputs across your model while preserving formula dependencies and relationships
  • You're debugging spreadsheet errors like #REF!, #VALUE!, or circular references and want Claude to trace them to their source and suggest fixes
  • You want to create new spreadsheets or populate existing templates with data while maintaining proper formula structure
  • You need to quickly build pivot tables or charts to visualize your data
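
To show what tracing an error to its source involves, here is a minimal sketch that treats a workbook as a graph of cells and the cells their formulas read. It illustrates the general idea only and is not a description of how Claude for Excel works internally. The function names, cell addresses, and values are all hypothetical.

```python
ERRORS = {"#REF!", "#VALUE!"}


def find_error_sources(start, values, precedents):
    """Hypothetical helper: return error cells whose own inputs are error-free."""
    sources, seen, stack = set(), set(), [start]
    while stack:
        cell = stack.pop()
        if cell in seen or values.get(cell) not in ERRORS:
            continue
        seen.add(cell)
        bad_inputs = [p for p in precedents.get(cell, []) if values.get(p) in ERRORS]
        if bad_inputs:
            stack.extend(bad_inputs)  # the error was inherited, so keep walking back
        else:
            sources.add(cell)         # no input is broken, so the error starts here
    return sources


def find_cycle(cell, precedents, path=()):
    """Hypothetical helper: return one circular reference reachable from cell, or None."""
    if cell in path:
        return list(path[path.index(cell):]) + [cell]
    for p in precedents.get(cell, []):
        cycle = find_cycle(p, precedents, path + (cell,))
        if cycle:
            return cycle
    return None


# Assumed sample workbook: displayed values, and the cells each formula reads.
values = {
    "Inputs!B2": 100,
    "Inputs!B3": "#REF!",
    "Model!C5": "#REF!",
    "Summary!D1": "#REF!",
}
precedents = {
    "Summary!D1": ["Model!C5"],
    "Model!C5": ["Inputs!B2", "Inputs!B3"],
}

print(find_error_sources("Summary!D1", values, precedents))  # {'Inputs!B3'}
print(find_cycle("A1", {"A1": ["B1"], "B1": ["C1"], "C1": ["A1"]}))  # ['A1', 'B1', 'C1', 'A1']
```

In this sample, three cells display #REF!, but only Inputs!B3 needs fixing; the other two inherit the error from it.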

Claude for PowerPoint

Claude for PowerPoint brings Claude into Microsoft PowerPoint as a sidebar, so you can draft, edit, and restructure presentations through conversation while keeping your existing template and brand styling intact.

When to use Claude for PowerPoint:

  • You want to turn an outline, document, or set of notes into a first-draft slide deck without building each slide by hand
  • You need to rewrite or tighten slide copy by shortening bullets, adding speaker notes, or adjusting tone for a specific audience
  • You're restructuring an existing deck and want help reordering sections, splitting dense slides, or merging overlapping ones
  • You want consistent titles, bullet styles, and layouts across the deck without fixing each slide manually
  • You'd like quick visual suggestions for a slide, such as which layout or chart type best fits the point you're making

Claude for Word

Claude for Word brings Claude into Microsoft Word as a sidebar, so you can draft, revise, and restructure the document you have open. It works with tracked changes and comments, and it pulls context from connected sources to ground what you write.

When to use Claude for Word:

  • You want to turn an outline or rough notes into a structured first draft in your team's template
  • You need to revise a section without leaving the document: tighten the writing, adjust the tone for a specific reader, or rework the structure
  • You're responding to reviewer comments and tracked changes and want help working through them in place
  • You want the draft grounded in source material you've connected, so claims in the document trace back to where they came from

Claude for Outlook

Claude for Outlook brings Claude into your inbox as a sidebar, so you can triage mail, draft replies with context from related threads and your calendar, and turn a long email chain into a clear summary or a set of next steps.

Claude in Chrome

Claude in Chrome is a browser extension that adds Claude as a sidebar in Google Chrome. It can observe what you're working on and take actions directly within your browser.

When to use Claude in Chrome:

  • You want to summarize articles, research papers, or web pages while browsing
  • You need help drafting email responses or managing your inbox
  • You're filling out repetitive forms and want to automate the process
  • You want to test website features or navigate multi-step workflows without manually clicking through each step
  • You need a browsing assistant that maintains context as you move between tabs and tasks, for example to pull information from niche internal tools, CRMs, or dashboards

Summary

Each of these tools extends Claude's capabilities into the specific environments where you work:

Tool | Best for | Where it runs
--- | --- | ---
Claude.ai | General tasks, research, writing, analysis, file creation | Web, desktop, and mobile apps
Claude Code | Software development, codebase navigation, git workflows | Terminal/command line, IDE, or your browser
Claude Cowork | Complex, multi-step tasks: research briefs, document creation, file organization, data analysis | Desktop (plus web and mobile: on Pro and Max plans, and in beta on Team plans and on Enterprise plans where an admin has enabled it)
Claude Tag | Team collaboration, meeting prep, quick answers in context | Slack workspace
Claude Design | UI prototypes, design exploration, design-system-aware mockups | Any conversation with Claude, plus claude.ai/design
Claude for Microsoft 365 | Editing in place and carrying context across documents | Excel, PowerPoint, Word, and Outlook sidebars
Claude in Chrome | Web research, email management, browser automation | Chrome browser sidebar

What's next

Wrap up with a short course recap and a quiz to earn your completion badge, which you can share on LinkedIn and with your team.