Working with skills

Lesson 7 · 15 min

In this lesson

By the end, you’ll be able to:
  • Explain what Skills are and how Claude uses them
  • Identify Anthropic's built-in Skills for document creation
  • Enable and manage Skills

What are Skills?

Skills are folders of instructions, scripts, and resources that Claude loads dynamically to improve performance on specialized tasks. Think of them as expertise packages: they teach Claude how to complete specific tasks in a repeatable way.
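
To make the "folder" idea concrete, here's a minimal sketch that builds a tiny Skill with one instruction file, one script, and one resource. It assumes the instructions live in a file named SKILL.md that opens with a name and description. The meeting-notes name, the subfolder names, and the file contents are hypothetical.

```python
import tempfile
from pathlib import Path

# Assumption: instructions live in SKILL.md, which opens with name/description.
SKILL_MD = """---
name: meeting-notes
description: Formats raw meeting notes into decisions and action items.
---

Follow resources/template.md, then run scripts/count_actions.py.
"""


def build_skill(parent):
    """Create a hypothetical Skill folder and return its file list."""
    root = Path(parent) / "meeting-notes"
    (root / "scripts").mkdir(parents=True)  # hypothetical subfolder for code
    (root / "resources").mkdir()            # hypothetical subfolder for templates
    (root / "SKILL.md").write_text(SKILL_MD)
    (root / "scripts" / "count_actions.py").write_text("print('placeholder')\n")
    (root / "resources" / "template.md").write_text("Decisions:\nAction items:\n")
    return sorted(
        p.relative_to(root).as_posix() for p in root.rglob("*") if p.is_file()
    )


with tempfile.TemporaryDirectory() as tmp:
    files = build_skill(tmp)

print(files)
# ['SKILL.md', 'resources/template.md', 'scripts/count_actions.py']
```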

You've already seen Skills at work if you've used Claude to create Excel spreadsheets, PowerPoint presentations, Word documents, or PDFs: Skills running behind the scenes power those file creation capabilities. But Skills go far beyond document creation. Custom Skills can codify entire repeatable workflows (a quarterly variance analysis methodology, a brand voice review process, or a compliance checklist) so Claude follows the same rigorous steps every time.
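
As a rough illustration of what "codifying a workflow" can mean, here's the kind of script a variance analysis Skill might bundle so the same rule applies every quarter. The function name, the 10% threshold, and the sample figures are all assumptions made up for this sketch.

```python
def flag_variances(budget, actual, threshold=0.10):
    """Return (item, variance, share of budget) for items that need review.

    Hypothetical helper: the 10% default threshold is an assumption.
    """
    flagged = []
    for item, planned in budget.items():
        variance = actual.get(item, 0) - planned
        if planned == 0:
            # A percentage is undefined here, so flag any unbudgeted spend.
            if variance != 0:
                flagged.append((item, variance, None))
        elif abs(variance / planned) > threshold:
            flagged.append((item, variance, variance / planned))
    # Largest absolute variance first.
    return sorted(flagged, key=lambda row: abs(row[1]), reverse=True)


# Illustrative figures only.
budget = {"Travel": 10000, "Software": 5000, "Events": 8000}
actual = {"Travel": 12500, "Software": 5200, "Events": 6000}

print(flag_variances(budget, actual))
# [('Travel', 2500, 0.25), ('Events', -2000, -0.25)]
```

Because the threshold and ordering are written down once, the review no longer depends on how you happen to phrase the request.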

Types of Skills

There are two categories of Skills you'll encounter:

  • Anthropic Skills are created and maintained by Anthropic. These include enhanced document creation capabilities for Excel, Word, PowerPoint, and PDF files. Claude invokes them automatically when relevant, so you don't need to do anything special to use them.
  • Custom Skills are ones you or your organization create for specialized workflows and domain-specific tasks. For example, you might create a Skill that applies your company's brand guidelines to presentations, structures meeting notes in a specific format, or runs your organization's data analysis workflows.

Enabling Skills

Skills are available on all plans. To use them, you'll need Code execution and file creation enabled, because Skills run in Claude's secure sandboxed computing environment.

Here's how to enable Skills on the web or in the desktop app:

  1. Click your name in the lower left corner, then go to Settings > Capabilities.
  2. Ensure that Code execution and file creation is toggled on. (On Team and Enterprise plans, you won't see this toggle, because an organization Owner controls it in Organization settings. Skip to step 3.)
  3. Open Customize > Skills from the left sidebar.
  4. Click a Skill to open it, then use the switch at the top of its page to turn it on or off.

For Enterprise plans, organization Owners need to make sure both Code execution and Skills are enabled in Organization settings before individual members can access them.

For Team plans, Skills are enabled by default at the organization level.

Once enabled, you'll see available Skills listed under Customize > Skills, including Anthropic's built-in Skills and any custom Skills you've uploaded.
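
If you're troubleshooting why a Skill isn't available, it can help to see the rules above as a single check. This is only a sketch of the logic: the function and parameter names are hypothetical, not real settings keys.

```python
def skill_is_usable(plan, skill_on, user_code_exec=None,
                    org_code_exec=None, org_skills=None):
    """Hypothetical checklist for whether a member can use a given Skill."""
    if plan in ("team", "enterprise"):
        # An Owner controls these settings, so members don't see the code execution toggle.
        return org_code_exec and org_skills and skill_on
    # Other plans: you control Code execution and file creation yourself.
    return user_code_exec and skill_on


print(skill_is_usable("individual", skill_on=True, user_code_exec=False))                  # False
print(skill_is_usable("team", skill_on=True, org_code_exec=True, org_skills=True))         # True
print(skill_is_usable("enterprise", skill_on=True, org_code_exec=True, org_skills=False))  # False
```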

Using Skills in practice

You typically don't need to think about Skills at all, because Claude selects them automatically based on your request. Here are some examples of prompts that would invoke Skills:

  • “Create an Excel spreadsheet tracking monthly expenses with formulas for totals”
  • “Turn this meeting notes document into a PowerPoint presentation”
  • “Generate a PDF report summarizing this data”
  • “Build a financial model in Excel with scenario analysis”
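
To build intuition for "request in, relevant Skill out," here's a toy model that routes prompts like these by keyword overlap. This is a swapped-in technique for illustration, not how Claude actually chooses a Skill, and the Skill names and descriptions are hypothetical.

```python
import re

# Hypothetical Skill names and descriptions.
SKILLS = {
    "spreadsheet": "excel spreadsheet formulas financial model",
    "presentation": "powerpoint presentation slides deck",
    "pdf": "pdf report",
}


def words(text):
    """Lowercase the text and split it into a set of words."""
    return set(re.findall(r"[a-z]+", text.lower()))


def pick_skill(request):
    """Toy keyword matching; an assumption, not Claude's real mechanism."""
    scores = {name: len(words(request) & words(desc))
              for name, desc in SKILLS.items()}
    best = max(scores, key=scores.get)
    return best if scores[best] > 0 else None  # no overlap: use no Skill


print(pick_skill("Generate a PDF report summarizing this data"))  # pdf
print(pick_skill("Tell me a joke"))                               # None
```

Even in this toy version, naming the output you want ("Excel," "PDF") is what makes the match unambiguous.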

When Claude uses a Skill, you'll see it mentioned in Claude's chain of thought as it works. The output is a downloadable file you can save to your computer or directly to Google Drive. (If Claude Slides and Claude Docs are turned on for you, asking for a deck or a document can create an artifact instead, which you keep working on with Claude and export when you're done. The "Creating with artifacts" lesson covers how the two differ.)

File execution

Claude works with you on slides, spreadsheets, and contract redlines

This lesson's video contains no spoken narration (screen demonstration with background audio only).

The same capability lets Claude work with your actual files, within a contained environment, and produce updated versions of them. (When you upload a file in Chat, Claude creates a new version rather than editing your original in place.) Upload slides, spreadsheets, contracts, or any other .xlsx, .pptx, .docx, or .pdf file, and watch as Claude creates slides, performs analyses, and adds suggested edits. When Claude is done, you can download the new files or open them in Drive.
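
The "new version, original untouched" pattern can be sketched in a few lines. This example uses a CSV file to stay simple; the file name, the _v2 suffix, and the figures are assumptions rather than Claude's actual naming or internals.

```python
import csv
import tempfile
from pathlib import Path


def add_total_row(source):
    """Read source, write an updated copy next to it, and return the copy's path."""
    with source.open(newline="") as f:
        rows = list(csv.reader(f))
    total = sum(int(row[1]) for row in rows[1:])  # skip the header row
    # Assumption: new versions get a hypothetical "_v2" suffix.
    target = source.with_name(f"{source.stem}_v2{source.suffix}")
    with target.open("w", newline="") as f:
        csv.writer(f).writerows(rows + [["Total", total]])
    return target


with tempfile.TemporaryDirectory() as tmp:
    original = Path(tmp) / "expenses.csv"
    original.write_text("Item,Amount\nRent,900\nFood,300\n")
    updated = add_total_row(original)
    original_lines = original.read_text().splitlines()
    updated_lines = updated.read_text().splitlines()

print(original_lines[-1])  # Food,300
print(updated_lines[-1])   # Total,1200
```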

Note: To use these capabilities, you'll need to give Claude access to external data sources. Turn on the "Allow limited network access" toggle when prompted:

[Image: Claude requesting permission to access external data, with the "Allow limited network access" toggle turned on]

Security considerations

Because Skills can include executable code, it's important to use them thoughtfully:

  • Only install custom Skills from trusted sources.
  • Anthropic's built-in Skills are tested and maintained by Anthropic.
  • Custom Skills you upload aren't visible to colleagues until you share them.
  • If you're installing a custom Skill from an external source, review its contents before use to understand what it does.
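
One way to start that review is to list what's inside a Skill before you install it. This sketch assumes the Skill arrives as a ZIP archive; the sample file names and the list of script extensions are hypothetical and not exhaustive.

```python
import io
import zipfile
from pathlib import PurePosixPath

# Assumption: a short, incomplete list of extensions that indicate code.
SCRIPT_SUFFIXES = {".py", ".sh", ".js"}


def review_skill(archive):
    """List an archive's files without extracting them, and single out scripts."""
    with zipfile.ZipFile(archive) as zf:
        names = sorted(i.filename for i in zf.infolist() if not i.is_dir())
    scripts = [n for n in names
               if PurePosixPath(n).suffix.lower() in SCRIPT_SUFFIXES]
    return names, scripts


# Build a hypothetical downloaded Skill in memory.
buffer = io.BytesIO()
with zipfile.ZipFile(buffer, "w") as zf:
    zf.writestr("brand-review/SKILL.md", "instructions")
    zf.writestr("brand-review/scripts/check.py", "print('hi')")

all_files, scripts = review_skill(buffer)
print(scripts)  # ['brand-review/scripts/check.py']
```

A listing like this only tells you what to read first. It doesn't prove a Skill is safe, so read the instruction files as well as the scripts.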

Creating custom Skills

While Anthropic's built-in Skills cover common document creation tasks, the real power of Skills comes from creating your own. Custom Skills let you teach Claude your specific workflows, brand guidelines, and ways of working, so Claude can apply that knowledge automatically whenever it's relevant.

The easiest way to create a custom Skill is through conversation with Claude itself. You don't need to write code or manually create files, because Claude handles the technical structure for you.

Here's how to create a Skill through conversation:

  1. Start a new chat and tell Claude what you want to create. For example: "I want to create a skill for writing quarterly business reviews" or "I need a skill that applies our brand guidelines to presentations."
  2. Answer Claude's questions. Claude will interview you about your workflow, asking things like: What should this skill do? What makes good output for this type of work? Can you give examples of when you'd use this skill?
  3. Upload reference materials if you have them. Templates, style guides, brand assets, or examples of work you're proud of all help Claude understand exactly what you're looking for.
  4. Save your Skill. When finished, Claude generates a file containing your properly structured Skill. Use Save skill on that file to add it to your Skills list, where it's ready for Claude to use.
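
If you're curious why Claude asks those interview questions, here's a rough sketch of how your answers could map onto an instruction file. It assumes the file opens with a name and description in YAML front matter; the helper, the section labels, and the sample answers are hypothetical, and Claude's actual output will differ.

```python
import json


def draft_skill_md(name, purpose, when_to_use, quality_bar, references=()):
    """Hypothetical helper: turn interview answers into Skill instructions."""
    description = f"{purpose} Use when {when_to_use}."
    lines = [
        "---",
        f"name: {name}",
        # Double-quoting keeps characters such as colons from breaking the YAML.
        f"description: {json.dumps(description)}",
        "---",
        "",
        "Good output:",  # assumption: section labels are illustrative
    ]
    lines += [f"- {item}" for item in quality_bar]
    if references:
        lines += ["", "Reference files:"] + [f"- {r}" for r in references]
    return "\n".join(lines) + "\n"


draft = draft_skill_md(
    name="quarterly-business-review",
    purpose="Writes quarterly business reviews.",          # What should it do?
    when_to_use="someone asks for a QBR",                  # When would you use it?
    quality_bar=["Lead with results", "End with risks"],   # What makes good output?
    references=["template.docx"],                          # Uploaded materials
)
print(draft)
```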

To see your Skills, open the Customize tab in the left sidebar. It lists every Skill available to you, and you can edit the Skills you use either manually or by chatting with Claude.

Your custom Skill will appear in your Skills list alongside Anthropic's built-in Skills. From then on, Claude will invoke it automatically whenever you work on relevant tasks, with no manual triggering needed. You can also improve a Skill over time: ask Claude to edit it, and Claude will update the files for you.

Don't see your Skill? Download the file Claude created and add it yourself: in Customize > Skills, click Add, then Upload skill.
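
If you change the downloaded files on your computer first, you may need to bundle the folder again before uploading. This sketch assumes the upload accepts a ZIP archive with the Skill's folder at the top level and a SKILL.md file inside it, so check the Help Center for the current format. The helper and folder names are hypothetical.

```python
import tempfile
import zipfile
from pathlib import Path


def package_skill(folder):
    """Zip a Skill folder, keeping the folder name as the top-level entry."""
    # Assumption: a Skill folder must contain SKILL.md.
    if not (folder / "SKILL.md").is_file():
        raise FileNotFoundError(f"No SKILL.md in {folder}")
    archive = folder.parent / f"{folder.name}.zip"
    with zipfile.ZipFile(archive, "w", zipfile.ZIP_DEFLATED) as zf:
        for path in sorted(folder.rglob("*")):
            if path.is_file():
                zf.write(path, path.relative_to(folder.parent).as_posix())
    return archive


with tempfile.TemporaryDirectory() as tmp:
    skill = Path(tmp) / "brand-guidelines"  # hypothetical Skill name
    skill.mkdir()
    (skill / "SKILL.md").write_text("instructions\n")
    with zipfile.ZipFile(package_skill(skill)) as zf:
        packaged = zf.namelist()

print(packaged)  # ['brand-guidelines/SKILL.md']
```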

Skills vs. Projects

If both Skills and projects give Claude more context, when should you use each? Think of it this way: projects store knowledge, and Skills perform tasks.

Projects are knowledge hubs. They hold the reference materials Claude needs to understand your work, such as project specs, meeting notes, and research documents. When you upload files to a project, Claude draws on that information across every conversation within that project.

Skills are procedural machines. They encode how Claude should execute a task: the specific steps, order of operations, and methodology you want followed every time. Skills shine when you have repeatable workflows you want Claude to run consistently.

The two features complement each other. A Skill can reference knowledge stored in a project. For example, your "customer call prep" Skill might pull from customer profiles uploaded to a project's knowledge base. The project provides the what (information), and the Skill provides the how (process).

            | Projects                                                   | Skills
------------|------------------------------------------------------------|----------------------------------------------------------------------
Purpose     | Store knowledge Claude references                          | Define processes Claude executes
Best for    | Long-term context, reference materials, team collaboration | Repeatable workflows, multi-step tasks, consistent methodology
Example     | Customer hub, research buddy, feedback generator           | Process guidelines (like brand or legal), blog drafting, PDF creation
Persistence | Knowledge available across all chats in the project        | Instructions applied when the skill is invoked
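
If you think in code, a loose analogy is data versus a function. In this sketch of the "customer call prep" example, a dictionary stands in for the project and a function stands in for the Skill. The customer names, fields, and steps are hypothetical, and this isn't how either feature is implemented.

```python
# The "what": stand-in for profiles uploaded to a project (hypothetical data).
project_knowledge = {
    "Example Co": {"renewal": "Q3", "open_issues": ["billing question"]},
    "Sample Ltd": {"renewal": "Q1", "open_issues": []},
}


def customer_call_prep(knowledge, customer):
    """The "how": stand-in for a Skill that runs the same steps for any customer."""
    profile = knowledge[customer]                         # 1. Look up the profile.
    issues = ", ".join(profile["open_issues"]) or "none"  # 2. Summarize open issues.
    return [                                              # 3. Use a fixed format.
        f"Customer: {customer}",
        f"Renewal: {profile['renewal']}",
        f"Open issues: {issues}",
    ]


print(customer_call_prep(project_knowledge, "Sample Ltd"))
# ['Customer: Sample Ltd', 'Renewal: Q1', 'Open issues: none']
```

You can update the profiles without touching the steps, or refine the steps without touching the profiles, which is why the two features pair well.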

Lesson reflection

Before moving on, consider:

  • What types of documents do you create regularly that could benefit from Claude's built-in Skills?
  • Are there repetitive workflows in your work that might be good candidates for custom Skills?
  • How might Skills change the way you think about document creation and data analysis?

What's next

In the next set of lessons, you'll start to expand Claude's reach with connectors. These tools make it easier to gather information and can let Claude take actions right inside the tools where your work happens.

For more information on Skills, including how to create your own custom Skills, visit the Anthropic Help Center.